# Agent SDK Development Plugin

A Claude Code plugin for creating and verifying Claude Agent SDK applications in Python and TypeScript.

## Overview

The Agent SDK Development Plugin covers two stages of building an Agent SDK application: initial scaffolding and verification against best practices. It starts new projects on the latest SDK version and checks that your application follows the patterns in the official documentation.

## Features

### Command: `/new-sdk-app`

Interactive command that guides you through creating a new Claude Agent SDK application.

**What it does:**
- Asks clarifying questions about your project (language, name, agent type, starting point, tooling)
- Checks for and installs the latest SDK version
- Creates all necessary project files and configuration
- Sets up environment files (`.env.example`, `.gitignore`)
- Provides a working example tailored to your use case
- Runs type checking (TypeScript) or syntax validation (Python)
- Automatically verifies the setup using the appropriate verifier agent
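
Python syntax can also be checked by hand at any time. This is a minimal sketch that compiles each file without running it. The names `find_syntax_error`, `validate_project`, and `SKIP_DIRS` are hypothetical.

```python
from pathlib import Path
from typing import Optional

# Assumption: these directories hold third-party code and can be skipped.
SKIP_DIRS = {".venv", "venv", "node_modules"}


def find_syntax_error(source: str, filename: str = "<string>") -> Optional[str]:
    """Hypothetical helper: return 'file:line: message', or None if the source compiles."""
    try:
        # compile() builds bytecode but does not execute the source.
        compile(source, filename, "exec")
    except SyntaxError as exc:
        return f"{filename}:{exc.lineno}: {exc.msg}"
    return None


def validate_project(root: Path) -> list[str]:
    """Hypothetical helper: collect the first syntax error from each .py file under root."""
    errors = []
    for path in sorted(root.rglob("*.py")):
        if SKIP_DIRS.intersection(path.relative_to(root).parts):
            continue
        error = find_syntax_error(path.read_text(encoding="utf-8"), str(path))
        if error:
            errors.append(error)
    return errors
```

Calling `validate_project(Path("."))` from the project root returns an empty list when every file compiles. Missing imports and type mistakes are not detected by this script.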

**Usage** (run inside a Claude Code session, not in your shell):
```bash
/new-sdk-app my-project-name
```

Or omit the name and the command will prompt for it:
```bash
/new-sdk-app
```

The command asks you for:
1. Language choice (TypeScript or Python)
2. Project name (if not provided)
3. Agent type (coding, business, custom)
4. Starting point (minimal, basic, or specific example)
5. Tooling preferences (npm/yarn/pnpm or pip/poetry)
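
The language answer determines both the tooling options and the verifier that runs afterward. The following sketch models that relationship using only the options listed in this README; `TOOLING`, `VERIFIERS`, and `plan_setup` are hypothetical names, not part of the plugin.

```python
# Hypothetical tables built from the options listed in this README.
TOOLING = {
    "typescript": ("npm", "yarn", "pnpm"),
    "python": ("pip", "poetry"),
}
VERIFIERS = {
    "typescript": "agent-sdk-verifier-ts",
    "python": "agent-sdk-verifier-py",
}


def plan_setup(language: str, tool: str) -> dict[str, str]:
    """Hypothetical helper: check that the tool fits the language and pick the verifier."""
    language = language.lower()
    if language not in TOOLING:
        raise ValueError(f"unsupported language: {language}")
    if tool not in TOOLING[language]:
        raise ValueError(f"{tool} is not a {language} tooling option")
    return {"language": language, "tool": tool, "verifier": VERIFIERS[language]}


print(plan_setup("TypeScript", "pnpm")["verifier"])  # → agent-sdk-verifier-ts
```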

**Example:**
```bash
/new-sdk-app customer-support-agent
# → Creates a new Agent SDK project for a customer support agent
# → Sets up TypeScript or Python environment
# → Installs latest SDK version
# → Verifies the setup automatically
```

### Agent: `agent-sdk-verifier-py`

Checks Python Agent SDK applications for correct setup and adherence to best practices.

**Verification checks:**
- SDK installation and version
- Python environment setup (`requirements.txt`, `pyproject.toml`)
- Correct SDK usage and patterns
- Agent initialization and configuration
- Environment and security (`.env`, API keys)
- Error handling and functionality
- Documentation completeness
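
Two of these checks are mechanical enough to approximate in a script: whether `requirements.txt` declares the SDK, and whether `.gitignore` excludes `.env`. This is a rough sketch rather than the agent's own logic; `declares_sdk` and `ignores_env` are hypothetical, and the ignore matching is a simplified stand-in for Git's rules.

```python
import re
from fnmatch import fnmatchcase


def declares_sdk(requirements: str) -> bool:
    """Hypothetical helper: True if requirements.txt lists claude-agent-sdk."""
    for line in requirements.splitlines():
        line = line.split("#", 1)[0].strip()  # drop comments
        match = re.match(r"[A-Za-z0-9._-]+", line)  # name before any version specifier
        if not match:
            continue
        # Normalize so claude_agent_sdk and Claude-Agent-SDK also match.
        name = re.sub(r"[-_.]+", "-", match.group()).lower()
        if name == "claude-agent-sdk":
            return True
    return False


def ignores_env(gitignore: str) -> bool:
    """Hypothetical helper: True if .gitignore appears to exclude a top-level .env."""
    ignored = False
    for line in gitignore.splitlines():
        line = line.strip()
        if not line or line.startswith("#"):
            continue
        negated = line.startswith("!")
        # Assumption: shell-style matching is close enough for simple patterns.
        pattern = line.lstrip("!").lstrip("/")
        if fnmatchcase(".env", pattern):
            ignored = not negated  # the last matching pattern wins
    return ignored
```

For an authoritative answer on the second check, run `git check-ignore .env` in the project root.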

**When to use:**
- After creating a new Python SDK project
- After modifying an existing Python SDK application
- Before deploying a Python SDK application

**Usage:**
The agent runs automatically after `/new-sdk-app` creates a Python project, or you can trigger it by asking:
```
"Verify my Python Agent SDK application"
"Check if my SDK app follows best practices"
```

**Output:**
A report containing:
- Overall status (PASS / PASS WITH WARNINGS / FAIL)
- Critical issues that prevent functionality
- Warnings about suboptimal patterns
- List of passed checks
- Specific recommendations with SDK documentation references

### Agent: `agent-sdk-verifier-ts`

Checks TypeScript Agent SDK applications for correct setup and adherence to best practices.

**Verification checks:**
- SDK installation and version
- TypeScript configuration (`tsconfig.json`)
- Correct SDK usage and patterns
- Type safety and imports
- Agent initialization and configuration
- Environment and security (`.env`, API keys)
- Error handling and functionality
- Documentation completeness
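
The installation check can be approximated by inspecting `package.json`. This minimal sketch assumes the npm package is named `@anthropic-ai/claude-agent-sdk` (confirm against the TypeScript SDK reference) and that the project should have a `start` script for `npm start`. It is not the agent's own logic, and `check_package_json` is a hypothetical name.

```python
import json

# Assumption: npm package name of the TypeScript Agent SDK.
SDK_PACKAGE = "@anthropic-ai/claude-agent-sdk"


def check_package_json(text: str) -> list[str]:
    """Hypothetical helper: list setup problems found in package.json contents."""
    manifest = json.loads(text)
    deps = manifest.get("dependencies", {})
    dev_deps = manifest.get("devDependencies", {})
    problems = []
    # The SDK is used at runtime, so look for it in dependencies only.
    if SDK_PACKAGE not in deps:
        problems.append(f"{SDK_PACKAGE} missing from dependencies")
    # The compiler may be listed in either section.
    if "typescript" not in deps and "typescript" not in dev_deps:
        problems.append("typescript is not declared")
    # Assumption: the project is launched with `npm start`.
    if "start" not in manifest.get("scripts", {}):
        problems.append("no start script")
    return problems
```

An empty list only means these entries are declared; type safety and SDK usage still need the compiler and the verifier agent.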

**When to use:**
- After creating a new TypeScript SDK project
- After modifying an existing TypeScript SDK application
- Before deploying a TypeScript SDK application

**Usage:**
The agent runs automatically after `/new-sdk-app` creates a TypeScript project, or you can trigger it by asking:
```
"Verify my TypeScript Agent SDK application"
"Check if my SDK app follows best practices"
```

**Output:**
A report containing:
- Overall status (PASS / PASS WITH WARNINGS / FAIL)
- Critical issues that prevent functionality
- Warnings about suboptimal patterns
- List of passed checks
- Specific recommendations with SDK documentation references

## Workflow Example

Here's a typical workflow using this plugin:

1. **Create a new project:**
```bash
/new-sdk-app code-reviewer-agent
```

2. **Answer the interactive questions:**
```
Language: TypeScript
Agent type: Coding agent (code review)
Starting point: Basic agent with common features
```

3. **Automatic verification:**
Because this is a TypeScript project, the command runs `agent-sdk-verifier-ts` to check the setup.

4. **Start developing:**
```bash
# Set your API key (this overwrites any existing .env file)
echo "ANTHROPIC_API_KEY=your_key_here" > .env

# Run your agent
npm start
```

5. **Verify after changes** by asking Claude Code:
```
"Verify my SDK application"
```
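
The `>` redirect in step 4 replaces the whole `.env` file. Once the file holds other settings, updating a single entry is safer. This is a minimal sketch, assuming plain `KEY=value` lines with no `export` prefix; `set_env_var` and `update_env_file` are hypothetical helpers.

```python
from pathlib import Path


def set_env_var(text: str, key: str, value: str) -> str:
    """Hypothetical helper: replace the first KEY= line, or append one if absent."""
    entry = f"{key}={value}"
    lines = text.splitlines()
    for index, line in enumerate(lines):
        # Assumption: entries are plain KEY=value lines.
        if line.startswith(f"{key}="):
            lines[index] = entry
            break
    else:
        # The loop finished without finding the key.
        lines.append(entry)
    return "\n".join(lines) + "\n"


def update_env_file(path: Path, key: str, value: str) -> None:
    """Hypothetical helper: apply set_env_var to a file, creating it if needed."""
    current = path.read_text(encoding="utf-8") if path.exists() else ""
    path.write_text(set_env_var(current, key, value), encoding="utf-8")
```

For example, `update_env_file(Path(".env"), "ANTHROPIC_API_KEY", "your_key_here")` sets the key and leaves the other entries in place.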

## Installation

This plugin is included in the Claude Code repository. To use it:

1. Ensure Claude Code is installed
2. Start a Claude Code session; the plugin's command and agents are available automatically

## Best Practices

- **Always use the latest SDK version**: `/new-sdk-app` checks for and installs the latest version
- **Verify before deploying**: Run the verifier agent for your language before each production deployment
- **Keep API keys secure**: Never commit `.env` files or hardcode API keys
- **Follow SDK documentation**: The verifier agents check against official patterns
- **Type check TypeScript projects**: Run `npx tsc --noEmit` regularly
- **Test your agents**: Create test cases for your agent's functionality
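
A quick scan before committing can catch an accidentally hardcoded key. This sketch assumes Anthropic API keys begin with `sk-ant-` and picks an arbitrary minimum length; `KEY_PATTERN` and `find_hardcoded_keys` are hypothetical names. It is a coarse filter, not a replacement for a dedicated secret scanner.

```python
import re

# Assumption: keys start with "sk-ant-"; the 10-character minimum is arbitrary.
KEY_PATTERN = re.compile(r"sk-ant-[A-Za-z0-9_-]{10,}")


def find_hardcoded_keys(source: str) -> list[int]:
    """Hypothetical helper: return 1-based line numbers that look like they hold a key."""
    # Report line numbers only, so the secret itself is never printed.
    return [
        number
        for number, line in enumerate(source.splitlines(), start=1)
        if KEY_PATTERN.search(line)
    ]
```

Code that reads the key from the environment, such as `os.environ["ANTHROPIC_API_KEY"]`, produces no matches.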

## Resources

- [Agent SDK Overview](https://docs.claude.com/en/api/agent-sdk/overview)
- [TypeScript SDK Reference](https://docs.claude.com/en/api/agent-sdk/typescript)
- [Python SDK Reference](https://docs.claude.com/en/api/agent-sdk/python)
- [Agent SDK Examples](https://docs.claude.com/en/api/agent-sdk/examples)

## Troubleshooting

### Type errors in TypeScript project

**Issue**: TypeScript project has type errors after creation

**Solution**:
- `/new-sdk-app` type checks the project automatically; run `npx tsc --noEmit` to list the current errors
- If errors persist, check that you're using the latest SDK version
- Verify your `tsconfig.json` matches SDK requirements
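
To check the SDK version, compare what is in `node_modules` with the latest published release. This minimal sketch assumes the package is named `@anthropic-ai/claude-agent-sdk` and that versions are plain dotted numbers with no pre-release suffix; `installed_version` and `is_outdated` are hypothetical helpers.

```python
import json
from pathlib import Path
from typing import Optional

# Assumption: npm package name of the TypeScript Agent SDK.
SDK_PACKAGE = "@anthropic-ai/claude-agent-sdk"


def installed_version(project_dir: Path) -> Optional[str]:
    """Hypothetical helper: read the SDK version from node_modules, or None if absent."""
    manifest = project_dir / "node_modules" / SDK_PACKAGE / "package.json"
    if not manifest.is_file():
        return None
    return json.loads(manifest.read_text(encoding="utf-8"))["version"]


def is_outdated(installed: str, latest: str) -> bool:
    """Hypothetical helper: compare dotted versions numerically."""
    # Integer tuples order 0.1.9 before 0.1.10, which string comparison does not.
    def parse(version: str) -> tuple[int, ...]:
        return tuple(int(part) for part in version.split("."))

    return parse(installed) < parse(latest)
```

The `latest` value can come from `npm view @anthropic-ai/claude-agent-sdk version`.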

### Python import errors

**Issue**: Cannot import from `claude_agent_sdk`

**Solution**:
- Activate your virtual environment first, if you use one
- Install dependencies into that environment: `pip install -r requirements.txt`
- Check that the SDK is installed: `pip show claude-agent-sdk`
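
A common cause is that `pip` installed the SDK for a different interpreter than the one running your code. This small sketch reports what the current interpreter sees, using only the standard library; `diagnose` is a hypothetical helper, and the virtual environment test assumes one created with `venv` or a compatible tool.

```python
import importlib.metadata
import importlib.util
import sys


def diagnose(module: str = "claude_agent_sdk", dist: str = "claude-agent-sdk") -> dict:
    """Hypothetical helper: describe how this interpreter sees the package."""
    try:
        version = importlib.metadata.version(dist)
    except importlib.metadata.PackageNotFoundError:
        version = None  # not installed for this interpreter
    return {
        "python": sys.executable,
        # Assumption: venv-style environments, where the two prefixes differ.
        "in_venv": sys.prefix != sys.base_prefix,
        # find_spec locates a top-level module without importing it.
        "importable": importlib.util.find_spec(module) is not None,
        "version": version,
    }


if __name__ == "__main__":
    for name, value in diagnose().items():
        print(f"{name}: {value}")
```

If `importable` is `False`, running `python -m pip install -r requirements.txt` with the same `python` installs the dependencies for that interpreter.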

### Verification fails with warnings

**Issue**: Verifier agent reports warnings

**Solution**:
- Review the specific warnings in the report
- Check the SDK documentation references provided
- Warnings don't prevent functionality but indicate areas for improvement

## Author

Ashwin Bhat (ashwin@anthropic.com)

## Version

1.0.1
