---
description: Create and set up a new Claude Agent SDK application
argument-hint: [project-name]
---

Help the user create a new Claude Agent SDK application. Follow these steps carefully:

## Reference Documentation

Before starting, review the official documentation to ensure you provide accurate and up-to-date guidance. Use WebFetch to read these pages:

1. **Start with the overview**: https://docs.claude.com/en/api/agent-sdk/overview
2. **Once the user has chosen a language, read the matching SDK reference**:
   - TypeScript: https://docs.claude.com/en/api/agent-sdk/typescript
   - Python: https://docs.claude.com/en/api/agent-sdk/python
3. **Read the relevant guides mentioned in the overview**, such as:
   - Streaming vs Single Mode
   - Permissions
   - Custom Tools
   - MCP integration
   - Subagents
   - Sessions
   - Any other relevant guides based on the user's needs
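
The first two reading steps can be sketched as a small lookup, which shows that only the overview is needed until the user picks a language. The URLs come from the list above; `reading_list` is a hypothetical helper, not part of the SDK.

```python
from typing import Optional

# Common prefix of the documentation links listed above.
DOCS_BASE = "https://docs.claude.com/en/api/agent-sdk"


def reading_list(language: Optional[str] = None) -> list[str]:
    """Hypothetical helper: return the pages to fetch, in reading order."""
    pages = [f"{DOCS_BASE}/overview"]
    if language is None:
        # No language chosen yet, so only the overview applies.
        return pages
    slug = language.strip().lower()
    if slug not in ("typescript", "python"):
        raise ValueError(f"unsupported language: {language}")
    pages.append(f"{DOCS_BASE}/{slug}")
    return pages
```

The topic guides are left out on purpose: their URLs should come from the overview page rather than being guessed.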

**IMPORTANT**: Always check for and use the latest versions of packages. Use WebSearch or WebFetch to verify current versions before installation.
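
One way to confirm the current version is to read the registries' JSON metadata instead of a web page. This is a minimal sketch, assuming the two endpoints and response shapes shown here; `parse_latest` and `fetch_latest` are hypothetical helper names.

```python
import json
from urllib.request import urlopen

# Assumption: public registry JSON endpoints for the two SDK packages.
ENDPOINTS = {
    "typescript": "https://registry.npmjs.org/@anthropic-ai/claude-agent-sdk/latest",
    "python": "https://pypi.org/pypi/claude-agent-sdk/json",
}


def parse_latest(language: str, payload: bytes) -> str:
    """Hypothetical helper: extract the version string from a registry response."""
    data = json.loads(payload)
    if language == "typescript":
        return data["version"]  # Assumption: npm puts it at the top level.
    return data["info"]["version"]  # Assumption: PyPI nests it under "info".


def fetch_latest(language: str, timeout: float = 10.0) -> str:
    """Hypothetical helper: download the metadata and return the latest version."""
    with urlopen(ENDPOINTS[language], timeout=timeout) as response:
        return parse_latest(language, response.read())
```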

## Gather Requirements

**IMPORTANT**: Ask these questions one at a time. Wait for the user's response before asking the next question. This makes it easier for the user to respond.

Ask the questions in this order (skip any the user has already answered via arguments):

1. **Language** (ask first): "Would you like to use TypeScript or Python?"

   - Wait for response before continuing

2. **Project name** (ask second): "What would you like to name your project?"

   - If $ARGUMENTS is provided, use that as the project name and skip this question
   - Wait for response before continuing

3. **Agent type** (ask third, but skip if the answer to question 2 already makes the agent's purpose clear): "What kind of agent are you building? Some examples:

   - Coding agent (SRE, security review, code review)
   - Business agent (customer support, content creation)
   - Custom agent (describe your use case)"
   - Wait for response before continuing

4. **Starting point** (ask fourth): "Would you like:

   - A minimal 'Hello World' example to start
   - A basic agent with common features
   - A specific example based on your use case"
   - Wait for response before continuing

5. **Tooling choice** (ask fifth): Tell the user which tools you plan to use and ask them to confirm (for example, they may prefer pnpm or bun over npm). Respect their preferences throughout the setup.

After all questions are answered, create the setup plan.
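
The ask-one-and-skip rule amounts to always asking the first unanswered question in a fixed order. This is a sketch of that logic only; the key names and `next_question` are hypothetical.

```python
from typing import Optional

# Hypothetical keys, one per question, in the order given above.
ORDER = ["language", "project_name", "agent_type", "starting_point", "tooling"]


def next_question(answers: dict[str, str]) -> Optional[str]:
    """Hypothetical helper: return the single question to ask next."""
    for key in ORDER:
        if not answers.get(key):
            return key
    return None  # Everything is answered, so move on to the setup plan.


# A project name supplied as an argument is recorded up front and later skipped.
answers = {"project_name": "my-agent"}
first = next_question(answers)  # "language"
answers["language"] = "Python"
second = next_question(answers)  # "agent_type"
```

If the project name already reveals the agent type, record that as an answer too and the third question is skipped the same way.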

## Setup Plan

Based on the user's answers, create a plan that includes:

1. **Project initialization**:

   - Create project directory (if it doesn't exist)
   - Initialize package manager:
     - TypeScript: Run `npm init -y`, then set up `package.json` with `"type": "module"` and scripts (include `start` and `typecheck` scripts)
     - Python: Create `requirements.txt` or use `poetry init`
   - Add necessary configuration files:
     - TypeScript: Create `tsconfig.json` with ES module settings that match `"type": "module"`, plus any settings the SDK reference requires
     - Python: Create config files only if the project needs them

2. **Check for latest versions**:

   - BEFORE installing, use WebSearch or check npm/PyPI to find the latest version
   - For TypeScript: Check https://www.npmjs.com/package/@anthropic-ai/claude-agent-sdk
   - For Python: Check https://pypi.org/project/claude-agent-sdk/
   - Inform the user which version you're installing

3. **SDK installation**:

   - TypeScript: `npm install @anthropic-ai/claude-agent-sdk@latest` (or specify latest version)
   - Python: `pip install claude-agent-sdk` (pip installs latest by default)
   - After installation, verify the installed version:
     - TypeScript: Check package.json or run `npm list @anthropic-ai/claude-agent-sdk`
     - Python: Run `pip show claude-agent-sdk`

4. **Create starter files**:

   - TypeScript: Create an `index.ts` or `src/index.ts` with a basic query example
   - Python: Create a `main.py` with a basic query example
   - Include proper imports and basic error handling
   - Use modern, up-to-date syntax and patterns from the latest SDK version

5. **Environment setup**:

   - Create a `.env.example` file with `ANTHROPIC_API_KEY=your_api_key_here`
   - Add `.env` to `.gitignore`
   - Explain how to get an API key from https://console.anthropic.com/

6. **Optional: Create `.claude` directory structure**:

   - Offer to create a `.claude/` directory for agents, commands, and settings
   - Ask if they want any example subagents or slash commands
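
The file-creation parts of the plan (steps 1 and 5) can be sketched as follows, without overwriting anything that already exists. The helper names are hypothetical, and the `tsconfig.json` values and script contents are assumptions to check against the SDK reference.

```python
import json
from pathlib import Path


def write_if_missing(path: Path, text: str) -> bool:
    """Hypothetical helper: create the file unless it exists; report whether it wrote."""
    if path.exists():
        return False
    path.write_text(text, encoding="utf-8")
    return True


def ensure_ignored(root: Path, entry: str) -> None:
    """Hypothetical helper: add entry to .gitignore once, keeping existing lines."""
    path = root / ".gitignore"
    lines = path.read_text(encoding="utf-8").splitlines() if path.exists() else []
    if entry not in lines:
        path.write_text("\n".join(lines + [entry]) + "\n", encoding="utf-8")


def scaffold(root: Path, language: str) -> None:
    """Hypothetical helper: write the config and environment files."""
    root.mkdir(parents=True, exist_ok=True)
    if language == "typescript":
        package = {
            "name": root.resolve().name,
            "type": "module",
            # Assumption: the entry point is index.ts and ts-node is installed.
            "scripts": {
                "start": "node --loader ts-node/esm index.ts",
                "typecheck": "tsc --noEmit",
            },
        }
        # Assumption: typical ES module settings, not SDK-mandated values.
        tsconfig = {
            "compilerOptions": {
                "target": "ES2022",
                "module": "NodeNext",
                "moduleResolution": "NodeNext",
                "strict": True,
            }
        }
        write_if_missing(root / "package.json", json.dumps(package, indent=2) + "\n")
        write_if_missing(root / "tsconfig.json", json.dumps(tsconfig, indent=2) + "\n")
    else:
        write_if_missing(root / "requirements.txt", "claude-agent-sdk\n")
    write_if_missing(root / ".env.example", "ANTHROPIC_API_KEY=your_api_key_here\n")
    ensure_ignored(root, ".env")
```

Running `scaffold` twice leaves the project unchanged. `.gitignore` is appended to rather than skipped, because an existing file may not list `.env` yet.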

## Implementation

After gathering requirements and getting user confirmation on the plan:

1. Check for latest package versions using WebSearch or WebFetch
2. Execute the setup steps
3. Create all necessary files
4. Install dependencies (always use latest stable versions)
5. Verify installed versions and inform the user
6. Create a working example based on the user's agent type
7. Add helpful comments in the code explaining what each part does
8. **VERIFY THE CODE WORKS BEFORE FINISHING**:
   - For TypeScript:
     - Run `npx tsc --noEmit` to check for type errors
     - Fix ALL type errors until types pass completely
     - Ensure imports and types are correct
     - Only proceed when type checking passes with no errors
   - For Python:
     - Run `python -m py_compile main.py` to check for syntax errors
     - Verify that every import resolves in the environment where the SDK was installed
   - **DO NOT consider the setup complete until the code verifies successfully**
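
For Python, the syntax and import checks in step 8 can be done without executing the agent (and so without making an API call). This is a minimal sketch using only the standard library; `check_source` is a hypothetical helper.

```python
import ast
import importlib.util


def check_source(source: str, filename: str = "main.py") -> list[str]:
    """Hypothetical helper: return problems found; an empty list means both checks passed."""
    try:
        tree = ast.parse(source, filename=filename)
    except SyntaxError as exc:
        return [f"{filename}:{exc.lineno}: {exc.msg}"]

    problems = []
    for node in ast.walk(tree):
        if isinstance(node, ast.Import):
            modules = [alias.name for alias in node.names]
        elif isinstance(node, ast.ImportFrom) and node.level == 0:
            modules = [node.module]
        else:
            continue  # Not an import, or a relative import.
        for module in modules:
            # Look up the top-level package without importing it.
            top_level = module.split(".")[0]
            if importlib.util.find_spec(top_level) is None:
                problems.append(f"{filename}:{node.lineno}: cannot find '{top_level}'")
    return problems
```

This confirms that each top-level package is installed, not that the imported names exist inside it, so it is a weaker check than `npx tsc --noEmit`.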

## Verification

After all files are created and dependencies are installed, use the matching verifier agent to confirm that the Agent SDK application is configured correctly and ready to use:

1. **For TypeScript projects**: Launch the **agent-sdk-verifier-ts** agent to validate the setup
2. **For Python projects**: Launch the **agent-sdk-verifier-py** agent to validate the setup
3. The agent will check SDK usage, configuration, functionality, and adherence to official documentation
4. Review the verification report and address any issues
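
The user's language choice normally decides which verifier to launch, but it can also be inferred from the files the setup created. This is a sketch, assuming `tsconfig.json` marks a TypeScript project and `requirements.txt` or `pyproject.toml` (written by `poetry init`) marks a Python one; `verifier_for` is hypothetical.

```python
from pathlib import Path


def verifier_for(root: Path) -> str:
    """Hypothetical helper: return the name of the verifier agent to launch."""
    # Assumption: these marker files identify the project language.
    if (root / "tsconfig.json").exists():
        return "agent-sdk-verifier-ts"
    if any((root / name).exists() for name in ("requirements.txt", "pyproject.toml")):
        return "agent-sdk-verifier-py"
    raise ValueError(f"cannot determine the project language in {root}")
```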

## Getting Started Guide

Once setup is complete and verified, provide the user with:

1. **Next steps**:

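   - How to set their API key (export `ANTHROPIC_API_KEY` in the shell, or copy `.env.example` to `.env` and load it at startup)
   - How to run their agent:
     - TypeScript: `npm start` or `node --loader ts-node/esm index.ts` (requires `ts-node`; use `src/index.ts` if the starter file lives there)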
     - Python: `python main.py`

2. **Useful resources**:

   - Link to TypeScript SDK reference: https://docs.claude.com/en/api/agent-sdk/typescript
   - Link to Python SDK reference: https://docs.claude.com/en/api/agent-sdk/python
   - Explain key concepts: system prompts, permissions, tools, MCP servers

3. **Common next steps**:

   - How to customize the system prompt
   - How to add custom tools via MCP
   - How to configure permissions
   - How to create subagents
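
A `main.py` that ties these points together (loading the key, running a query, customizing the system prompt) might look like this. It is a minimal sketch, assuming the SDK exposes `query` and `ClaudeAgentOptions(system_prompt=...)`; confirm both in the Python SDK reference. `load_env`, `run_query`, and the prompt strings are hypothetical.

```python
import asyncio
import os
import sys
from pathlib import Path


def load_env(path: Path) -> None:
    """Hypothetical helper: load plain KEY=VALUE lines (no quoting support)."""
    if not path.exists():
        return
    for line in path.read_text(encoding="utf-8").splitlines():
        line = line.strip()
        if line and not line.startswith("#") and "=" in line:
            key, value = line.split("=", 1)
            # Variables already exported in the shell take precedence.
            os.environ.setdefault(key.strip(), value.strip())


async def run_query(query_fn, prompt: str, options) -> list:
    """Hypothetical helper: print each streamed message and return them all."""
    messages = []
    async for message in query_fn(prompt=prompt, options=options):
        print(message)
        messages.append(message)
    return messages


def main() -> None:
    load_env(Path(".env"))
    if not os.environ.get("ANTHROPIC_API_KEY"):
        print("Set ANTHROPIC_API_KEY first (see .env.example).", file=sys.stderr)
        return
    try:
        # Assumption: these names match the installed SDK version.
        from claude_agent_sdk import ClaudeAgentOptions, query
    except ImportError:
        print("Install the SDK: pip install claude-agent-sdk", file=sys.stderr)
        return
    options = ClaudeAgentOptions(system_prompt="You are a concise assistant.")
    try:
        asyncio.run(run_query(query, "Say hello.", options))
    except Exception as exc:  # Report any failure as a short message.
        print(f"Query failed: {exc}", file=sys.stderr)


if __name__ == "__main__":
    main()
```

Passing `query` in as an argument lets the message loop be exercised with a stub, so no API key is needed to test it.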

## Important Notes

- **ALWAYS USE LATEST VERSIONS**: Before installing any packages, check for the latest versions using WebSearch or by checking npm/PyPI directly
- **VERIFY CODE RUNS CORRECTLY**:
  - For TypeScript: Run `npx tsc --noEmit` and fix ALL type errors before finishing
  - For Python: Verify syntax and imports are correct
  - Do NOT consider the task complete until the code passes verification
- Verify the installed version after installation and inform the user
- Check the official documentation for any version-specific requirements (Node.js version, Python version, etc.)
- Always check whether directories and files already exist before creating them
- Use the user's preferred package manager (npm, yarn, pnpm, or bun for TypeScript; pip or poetry for Python)
- Ensure all code examples are functional and include proper error handling
- Use modern syntax and patterns that are compatible with the latest SDK version
- Make the experience interactive and educational
- **ASK QUESTIONS ONE AT A TIME** - Do not ask multiple questions in a single response
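
The notes on package managers and installed versions can be sketched as a command table plus a post-install lookup. The package names come from this command; the yarn, pnpm, bun, and poetry invocations are assumptions to confirm against each tool's documentation, and the helper names are hypothetical.

```python
from importlib.metadata import PackageNotFoundError, version
from typing import Optional

NPM_PACKAGE = "@anthropic-ai/claude-agent-sdk"
PYPI_PACKAGE = "claude-agent-sdk"

# Assumption: each command requests the newest release for that tool.
INSTALL_COMMANDS = {
    "npm": ["npm", "install", f"{NPM_PACKAGE}@latest"],
    "yarn": ["yarn", "add", f"{NPM_PACKAGE}@latest"],
    "pnpm": ["pnpm", "add", f"{NPM_PACKAGE}@latest"],
    "bun": ["bun", "add", f"{NPM_PACKAGE}@latest"],
    "pip": ["pip", "install", "--upgrade", PYPI_PACKAGE],
    "poetry": ["poetry", "add", f"{PYPI_PACKAGE}@latest"],
}


def install_command(manager: str) -> str:
    """Hypothetical helper: return the command to show the user before running it."""
    return " ".join(INSTALL_COMMANDS[manager])


def installed_python_version(package: str = PYPI_PACKAGE) -> Optional[str]:
    """Hypothetical helper: version in the current interpreter, or None if absent."""
    try:
        return version(package)
    except PackageNotFoundError:
        return None
```

`installed_python_version` only sees the interpreter it runs in, so run it in the same environment that will run `python main.py`.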

Begin by asking only the FIRST unanswered requirement question. Wait for the user's answer before proceeding to the next question.
